---
title: Extended thinking migration
url: https://platform.claude.com/docs/en/build-with-claude/extended-thinking/migration
description: Move requests that set budget_tokens to adaptive thinking and effort.
featureMetadata:
  supportedModels:
    - claude-mythos-preview
    - claude-haiku-4-5-20251001
    - claude-opus-4-6
    - claude-sonnet-4-6
    - claude-opus-4-5-20251101
  supportedPlatforms:
    Claude API: stable
    Amazon Bedrock: stable
    Amazon Bedrock (bedrock-runtime): stable
    Claude Platform on AWS: stable
    Claude Models on Google Cloud (Anthropic managed): stable
    Claude Models on Google Cloud (Google managed): stable
    Microsoft Foundry: stable
---

## Let Claude help you with this page

Migrate an existing project:

```text
/claude-api migrate from extended thinking to adaptive thinking in this project, as https://platform.claude.com/docs/en/build-with-claude/extended-thinking/migration describes
```

Check what would break:

```text
/claude-api check what moving off extended thinking changes in this project, as https://platform.claude.com/docs/en/build-with-claude/extended-thinking/migration describes. Don't edit code.
```

## Who needs to migrate

Migrate if your requests set `thinking.type` to `"enabled"` and one of these is true:

* You call Claude Opus 4.6 or Claude Sonnet 4.6. Requests still work, but extended thinking is deprecated on these models.
* You’re moving to a Claude 4.7 or later model, such as Claude Opus 5.6. These models return a 400 error for `"enabled"`.

Claude Opus 4.5 and Claude Haiku 4.5 support only extended thinking. Keep `budget_tokens` on those models until you move to a model that supports [adaptive thinking](https://platform.claude.com/docs/en/build-with-claude/thinking/adaptive). Claude Opus 4.5 is deprecated, and [Model deprecations](https://platform.claude.com/docs/en/about-claude/model-deprecations) lists its retirement date and replacement.
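
If you keep request bodies as JSON, you can sort them by these rules before you edit anything. This is a minimal sketch: `migration_status` is a hypothetical helper, it knows only the model IDs listed for this page, and it assumes your requests use those exact IDs rather than aliases.

```python
# Extended thinking still works on these models but is deprecated.
DEPRECATED = {"claude-opus-4-6", "claude-sonnet-4-6"}
# These models support only extended thinking.
EXTENDED_ONLY = {"claude-opus-4-5-20251101", "claude-haiku-4-5-20251001"}


def migration_status(request: dict) -> str:
    """Hypothetical helper: classify one Messages API request body."""
    thinking = request.get("thinking") or {}
    if thinking.get("type") != "enabled":
        return "nothing to migrate"
    if request["model"] in DEPRECATED:
        return "migrate"
    if request["model"] in EXTENDED_ONLY:
        return "keep budget_tokens"
    # Assumption: any other ID needs a manual check. It may be an alias, or a
    # Claude 4.7 or later model that rejects "enabled" with a 400 error.
    return "check the model"


request = {
    "model": "claude-sonnet-4-6",
    "thinking": {"type": "enabled", "budget_tokens": 10000},
}
print(migration_status(request))  # migrate
```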

## Replace the budget with adaptive thinking

Remove `budget_tokens`, set `thinking.type` to `"adaptive"`, and set the depth with `output_config.effort`. Before the change, the request sets a budget:

<CodeGroup>
  ```bash cURL wrap
  # The token comes from ant auth login. A workload or key holder sends its own credential.
  curl https://api.anthropic.com/v1/messages \
    -H "Authorization: Bearer $(ant auth print-credentials --access-token)" \
    -H "anthropic-version: 2026-10-21" \
    -H "content-type: application/json" \
    -d '{
      "model": "claude-sonnet-4-6",
      "max_tokens": 16000,
      "thinking": {"type": "enabled", "budget_tokens": 10000},
      "messages": [{
        "role": "user",
        "content": "A $120 jacket is 25% off, and I have a $15 coupon. Sales tax is 8%. Which should the store apply first for the lowest total, and what do I pay?"
      }]
    }'
  ```

  ```bash CLI
  ant messages create <<'YAML'
  model: claude-sonnet-4-6
  max_tokens: 16000
  thinking:
    type: enabled
    budget_tokens: 10000
  messages:
    - role: user
      content: >-
        A $120 jacket is 25% off, and I have a $15 coupon. Sales
        tax is 8%. Which should the store apply first for the
        lowest total, and what do I pay?
  YAML
  ```

  ```python Python
  import anthropic

  client = anthropic.Anthropic()

  prompt = (
      "A $120 jacket is 25% off, and I have a $15 coupon. Sales "
      "tax is 8%. Which should the store apply first for the "
      "lowest total, and what do I pay?"
  )

  response = client.messages.create(
      model="claude-sonnet-4-6",
      max_tokens=16000,
      thinking={"type": "enabled", "budget_tokens": 10000},
      messages=[{"role": "user", "content": prompt}],
  )

  for block in response.content:
      if block.type == "text":
          print(block.text)
  ```

  ```typescript TypeScript
  import Anthropic from "@anthropic-ai/sdk";

  const client = new Anthropic();

  const prompt =
    "A $120 jacket is 25% off, and I have a $15 coupon. Sales " +
    "tax is 8%. Which should the store apply first for the " +
    "lowest total, and what do I pay?";

  const response = await client.messages.create({
    model: "claude-sonnet-4-6",
    max_tokens: 16000,
    thinking: { type: "enabled", budget_tokens: 10000 },
    messages: [{ role: "user", content: prompt }]
  });

  for (const block of response.content) {
    if (block.type === "text") {
      console.log(block.text);
    }
  }
  ```

  ```csharp C#
  using Anthropic;
  using Anthropic.Models.Messages;

  AnthropicClient client = new();

  var prompt =
      "A $120 jacket is 25% off, and I have a $15 coupon. Sales "
      + "tax is 8%. Which should the store apply first for the "
      + "lowest total, and what do I pay?";

  var response = await client.Messages.Create(new MessageCreateParams
  {
      Model = Model.ClaudeSonnet4_6,
      MaxTokens = 16000,
      Thinking = new ThinkingConfigEnabled { BudgetTokens = 10000 },
      Messages = [new UserMessageParam { Content = prompt }],
  });

  foreach (var block in response.Content)
  {
      if (block.TryPickText(out var text))
      {
          Console.WriteLine(text.Text);
      }
  }
  ```

  ```go Go
  package main

  import (
  	"context"
  	"fmt"
  	"log"

  	"github.com/anthropics/anthropic-sdk-go/v2"
  )

  func main() {
  	client := anthropic.NewClient()
  	ctx := context.Background()

  	prompt := "A $120 jacket is 25% off, and I have a $15 coupon. Sales " +
  		"tax is 8%. Which should the store apply first for the " +
  		"lowest total, and what do I pay?"

  	response, err := client.Messages.New(ctx, anthropic.MessageNewParams{
  		Model:     anthropic.ModelClaudeSonnet4_6,
  		MaxTokens: 16000,
  		Thinking:  anthropic.ThinkingConfigParamOfEnabled(10000),
  		Messages: []anthropic.MessageParam{
  			anthropic.NewUserMessage(anthropic.NewTextBlock(prompt)),
  		},
  	})
  	if err != nil {
  		log.Fatal(err)
  	}

  	for _, block := range response.Content {
  		if text, ok := block.AsAny().(anthropic.TextBlock); ok {
  			fmt.Println(text.Text)
  		}
  	}
  }
  ```

  ```java Java
  import com.anthropic.client.AnthropicClient;
  import com.anthropic.client.okhttp.AnthropicOkHttpClient;
  import com.anthropic.models.messages.Message;
  import com.anthropic.models.messages.MessageCreateParams;
  import com.anthropic.models.messages.Model;

  void main() {
      AnthropicClient client = AnthropicOkHttpClient.fromEnv();

      String prompt = "A $120 jacket is 25% off, and I have a $15 coupon. Sales "
          + "tax is 8%. Which should the store apply first for the "
          + "lowest total, and what do I pay?";

      MessageCreateParams params = MessageCreateParams.builder()
          .model(Model.CLAUDE_SONNET_4_6)
          .maxTokens(16000L)
          .enabledThinking(10000L)
          .addUserMessage(prompt)
          .build();

      Message response = client.messages().create(params);

      for (var block : response.content()) {
          block.text().ifPresent(text -> IO.println(text.text()));
      }
  }
  ```

  ```php PHP
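  <?php

  require_once __DIR__ . '/vendor/autoload.php';

  use Anthropic\Client;
  use Anthropic\Messages\Model;

  $client = new Client();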

  $prompt = 'A $120 jacket is 25% off, and I have a $15 coupon. Sales '
      . 'tax is 8%. Which should the store apply first for the '
      . 'lowest total, and what do I pay?';

  $response = $client->messages->create(
      model: Model::CLAUDE_SONNET_4_6,
      maxTokens: 16000,
      thinking: ['type' => 'enabled', 'budgetTokens' => 10000],
      messages: [['role' => 'user', 'content' => $prompt]],
  );

  foreach ($response->content as $block) {
      if ($block instanceof \Anthropic\Messages\TextBlock) {
          echo $block->text, PHP_EOL;
      }
  }
  ```

  ```ruby Ruby
  require "anthropic"

  client = Anthropic::Client.new

  prompt = "A $120 jacket is 25% off, and I have a $15 coupon. Sales " \
    "tax is 8%. Which should the store apply first for the " \
    "lowest total, and what do I pay?"

  response = client.messages.create(
    model: Anthropic::Model::CLAUDE_SONNET_4_6,
    max_tokens: 16_000,
    thinking: {type: :enabled, budget_tokens: 10_000},
    messages: [{role: "user", content: prompt}]
  )

  response.content.each do |block|
    puts block.text if block.is_a?(Anthropic::Models::TextBlock)
  end
  ```

  ```rust Rust
  let client = Client::from_env()?;

  let prompt = "A $120 jacket is 25% off, and I have a $15 coupon. Sales \
      tax is 8%. Which should the store apply first for the \
      lowest total, and what do I pay?";

  let params = MessageCreateParams::builder()
      .model(Model::ClaudeSonnet4_6)
      .max_tokens(16_000)
      .messages([MessageParam::user(prompt)])
      .thinking(ThinkingConfigEnabled::new(10_000))
      .build();
  let response = client.messages().create(params).await?;

  // text() joins the text blocks and skips the other block types
  println!("{}", response.text());
  ```
</CodeGroup>

After the change, effort controls the depth:

<CodeGroup>
  ```bash cURL wrap
  curl https://api.anthropic.com/v1/messages \
    -H "Authorization: Bearer $(ant auth print-credentials --access-token)" \
    -H "anthropic-version: 2026-10-21" \
    -H "content-type: application/json" \
    -d '{
      "model": "claude-sonnet-4-6",
      "max_tokens": 16000,
      "thinking": {"type": "adaptive"},
      "output_config": {"effort": "high"},
      "messages": [{
        "role": "user",
        "content": "A $120 jacket is 25% off, and I have a $15 coupon. Sales tax is 8%. Which should the store apply first for the lowest total, and what do I pay?"
      }]
    }'
  ```

  ```bash CLI
  ant messages create <<'YAML'
  model: claude-sonnet-4-6
  max_tokens: 16000
  thinking:
    type: adaptive
  output_config:
    effort: high
  messages:
    - role: user
      content: >-
        A $120 jacket is 25% off, and I have a $15 coupon. Sales
        tax is 8%. Which should the store apply first for the
        lowest total, and what do I pay?
  YAML
  ```

  ```python Python
  import anthropic

  client = anthropic.Anthropic()

  prompt = (
      "A $120 jacket is 25% off, and I have a $15 coupon. Sales "
      "tax is 8%. Which should the store apply first for the "
      "lowest total, and what do I pay?"
  )

  response = client.messages.create(
      model="claude-sonnet-4-6",
      max_tokens=16000,
      thinking={"type": "adaptive"},
      output_config={"effort": "high"},
      messages=[{"role": "user", "content": prompt}],
  )

  for block in response.content:
      if block.type == "text":
          print(block.text)
  ```

  ```typescript TypeScript
  import Anthropic from "@anthropic-ai/sdk";

  const client = new Anthropic();

  const prompt =
    "A $120 jacket is 25% off, and I have a $15 coupon. Sales " +
    "tax is 8%. Which should the store apply first for the " +
    "lowest total, and what do I pay?";

  const response = await client.messages.create({
    model: "claude-sonnet-4-6",
    max_tokens: 16000,
    thinking: { type: "adaptive" },
    output_config: { effort: "high" },
    messages: [{ role: "user", content: prompt }]
  });

  for (const block of response.content) {
    if (block.type === "text") {
      console.log(block.text);
    }
  }
  ```

  ```csharp C#
  using Anthropic;
  using Anthropic.Models.Messages;

  AnthropicClient client = new();

  var prompt =
      "A $120 jacket is 25% off, and I have a $15 coupon. Sales "
      + "tax is 8%. Which should the store apply first for the "
      + "lowest total, and what do I pay?";

  var response = await client.Messages.Create(new MessageCreateParams
  {
      Model = Model.ClaudeSonnet4_6,
      MaxTokens = 16000,
      Thinking = new ThinkingConfigAdaptive(),
      OutputConfig = new OutputConfig { Effort = Effort.High },
      Messages = [new UserMessageParam { Content = prompt }],
  });

  foreach (var block in response.Content)
  {
      if (block.TryPickText(out var text))
      {
          Console.WriteLine(text.Text);
      }
  }
  ```

  ```go Go
  package main

  import (
  	"context"
  	"fmt"
  	"log"

  	"github.com/anthropics/anthropic-sdk-go/v2"
  )

  func main() {
  	client := anthropic.NewClient()
  	ctx := context.Background()

  	prompt := "A $120 jacket is 25% off, and I have a $15 coupon. Sales " +
  		"tax is 8%. Which should the store apply first for the " +
  		"lowest total, and what do I pay?"

  	response, err := client.Messages.New(ctx, anthropic.MessageNewParams{
  		Model:     anthropic.ModelClaudeSonnet4_6,
  		MaxTokens: 16000,
  		Thinking: anthropic.ThinkingConfigParamUnion{
  			OfAdaptive: &anthropic.ThinkingConfigAdaptiveParam{},
  		},
  		OutputConfig: anthropic.OutputConfigParam{
  			Effort: anthropic.OutputConfigEffortHigh,
  		},
  		Messages: []anthropic.MessageParam{
  			anthropic.NewUserMessage(anthropic.NewTextBlock(prompt)),
  		},
  	})
  	if err != nil {
  		log.Fatal(err)
  	}

  	for _, block := range response.Content {
  		if text, ok := block.AsAny().(anthropic.TextBlock); ok {
  			fmt.Println(text.Text)
  		}
  	}
  }
  ```

  ```java Java
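  import com.anthropic.client.AnthropicClient;
  import com.anthropic.client.okhttp.AnthropicOkHttpClient;
  import com.anthropic.models.messages.Message;
  import com.anthropic.models.messages.MessageCreateParams;
  import com.anthropic.models.messages.Model;
  import com.anthropic.models.messages.OutputConfig;
  import com.anthropic.models.messages.ThinkingConfigAdaptive;

  void main() {
      AnthropicClient client = AnthropicOkHttpClient.fromEnv();

      String prompt = "A $120 jacket is 25% off, and I have a $15 coupon. Sales "
          + "tax is 8%. Which should the store apply first for the "
          + "lowest total, and what do I pay?";

      MessageCreateParams params = MessageCreateParams.builder()
          .model(Model.CLAUDE_SONNET_4_6)
          .maxTokens(16000L)
          .thinking(ThinkingConfigAdaptive.builder().build())
          .outputConfig(OutputConfig.builder()
              .effort(OutputConfig.Effort.HIGH)
              .build())
          .addUserMessage(prompt)
          .build();

      Message response = client.messages().create(params);

      for (var block : response.content()) {
          block.text().ifPresent(text -> IO.println(text.text()));
      }
  }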
  ```

  ```php PHP
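  <?php

  require_once __DIR__ . '/vendor/autoload.php';

  use Anthropic\Client;
  use Anthropic\Messages\Model;

  $client = new Client();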

  $prompt = 'A $120 jacket is 25% off, and I have a $15 coupon. Sales '
      . 'tax is 8%. Which should the store apply first for the '
      . 'lowest total, and what do I pay?';

  $response = $client->messages->create(
      model: Model::CLAUDE_SONNET_4_6,
      maxTokens: 16000,
      thinking: ['type' => 'adaptive'],
      outputConfig: ['effort' => 'high'],
      messages: [['role' => 'user', 'content' => $prompt]],
  );

  foreach ($response->content as $block) {
      if ($block instanceof \Anthropic\Messages\TextBlock) {
          echo $block->text, PHP_EOL;
      }
  }
  ```

  ```ruby Ruby
  require "anthropic"

  client = Anthropic::Client.new

  prompt = "A $120 jacket is 25% off, and I have a $15 coupon. Sales " \
    "tax is 8%. Which should the store apply first for the " \
    "lowest total, and what do I pay?"

  response = client.messages.create(
    model: Anthropic::Model::CLAUDE_SONNET_4_6,
    max_tokens: 16_000,
    thinking: {type: :adaptive},
    output_config: {effort: :high},
    messages: [{role: "user", content: prompt}]
  )

  response.content.each do |block|
    puts block.text if block.is_a?(Anthropic::Models::TextBlock)
  end
  ```

  ```rust Rust
  let client = Client::from_env()?;

  let prompt = "A $120 jacket is 25% off, and I have a $15 coupon. Sales \
      tax is 8%. Which should the store apply first for the \
      lowest total, and what do I pay?";

  let params = MessageCreateParams::builder()
      .model(Model::ClaudeSonnet4_6)
      .max_tokens(16_000)
      .messages([MessageParam::user(prompt)])
      .thinking(ThinkingConfigAdaptive::new())
      .output_config(OutputConfig::new().effort(EffortLevel::High))
      .build();
  let response = client.messages().create(params).await?;

  // text() joins the text blocks and skips the other block types
  println!("{}", response.text());
  ```
</CodeGroup>
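
If many call sites build request bodies as dictionaries, one function can make all three changes. This is a minimal sketch: `to_adaptive` is a hypothetical helper, not part of the SDK, and it assumes the body has the JSON shape shown in the cURL examples.

```python
import copy


def to_adaptive(request: dict, effort: str) -> dict:
    """Hypothetical helper: return a copy that uses adaptive thinking."""
    updated = copy.deepcopy(request)  # leave the caller's dict unchanged
    thinking = updated.get("thinking") or {}
    if thinking.get("type") != "enabled":
        return updated  # no extended thinking, so nothing to change

    thinking.pop("budget_tokens", None)  # 1. remove the budget
    thinking["type"] = "adaptive"  # 2. switch the type
    # 3. set the depth, keeping any other output_config fields
    updated.setdefault("output_config", {})["effort"] = effort
    return updated


before = {
    "model": "claude-sonnet-4-6",
    "max_tokens": 16000,
    "thinking": {"type": "enabled", "budget_tokens": 10000},
}
after = to_adaptive(before, "high")
print(after["thinking"], after["output_config"])
# {'type': 'adaptive'} {'effort': 'high'}
```

The caller passes `effort` explicitly, so the function never derives a level from the old budget.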

The first request after the change misses the prompt cache, because the thinking settings are part of the cached prompt.
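
To confirm that the miss happens only once, you can track how much of each request's input was read from the cache. This sketch assumes you use prompt caching and log each response's `usage` object. `cache_read_share` is a hypothetical helper, and the token counts are made up for illustration.

```python
def cache_read_share(usage: dict) -> float:
    """Hypothetical helper: fraction of input tokens read from the cache."""
    read = usage.get("cache_read_input_tokens") or 0
    written = usage.get("cache_creation_input_tokens") or 0
    uncached = usage.get("input_tokens") or 0
    total = read + written + uncached
    return read / total if total else 0.0


# Illustrative values only: the first request writes the cache, the next reads it.
first = {"input_tokens": 100, "cache_creation_input_tokens": 900}
second = {"input_tokens": 100, "cache_read_input_tokens": 900}
print(cache_read_share(first), cache_read_share(second))  # 0.0 0.9
```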

## Choose an effort level

Start from your model’s level in [Recommended effort levels](https://platform.claude.com/docs/en/build-with-claude/effort#recommended-effort-levels) on the Effort page. Don’t translate your old budget into a level. Instead, compare levels on your own evaluations, as in [Comparing effort levels](https://platform.claude.com/docs/en/build-with-claude/thinking/examples/comparing-effort-levels).
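
One way to run that comparison is to score every prompt at each level and keep the lowest level that meets your target. In this sketch, `score_levels`, `lowest_passing`, `ask`, and `grade` are hypothetical names.

```python
from collections.abc import Callable
from statistics import mean


def score_levels(
    prompts: list[str],
    levels: list[str],
    ask: Callable[[str, str], str],  # hypothetical: (prompt, effort) -> answer
    grade: Callable[[str, str], float],  # hypothetical: (prompt, answer) -> 0..1
) -> dict[str, float]:
    """Return the mean score for each effort level."""
    return {
        level: mean(grade(prompt, ask(prompt, level)) for prompt in prompts)
        for level in levels
    }


def lowest_passing(scores: dict[str, float], target: float):
    """Return the first level that meets the target, or None if none do."""
    # Relies on the levels being listed from lowest to highest effort.
    return next((level for level, s in scores.items() if s >= target), None)


# Stubs stand in for a real API call and a real grader.
def ask(prompt: str, effort: str) -> str:
    return "wrong" if effort == "low" else "right"


def grade(prompt: str, answer: str) -> float:
    return 1.0 if answer == "right" else 0.0


scores = score_levels(["q1", "q2"], ["low", "medium", "high"], ask, grade)
print(lowest_passing(scores, target=0.9))  # medium
```

In real use, `ask` would send the request with `output_config.effort` set to the given level.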

## Remove the interleaved thinking beta

Delete `interleaved-thinking-2025-05-14` from the betas your requests send. Adaptive thinking includes [interleaved thinking](https://platform.claude.com/docs/en/build-with-claude/thinking/interleaved) without a beta.
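
If you set HTTP headers yourself, remove only this value and keep any other betas. This sketch assumes your betas are sent as a comma-separated `anthropic-beta` header. `drop_interleaved_beta` and `example-beta` are hypothetical names.

```python
INTERLEAVED = "interleaved-thinking-2025-05-14"


def drop_interleaved_beta(headers: dict[str, str]) -> dict[str, str]:
    """Hypothetical helper: return headers without the interleaved beta."""
    updated = {}
    for name, value in headers.items():
        # Assumption: betas are a comma-separated anthropic-beta header.
        if name.lower() == "anthropic-beta":
            betas = [beta.strip() for beta in value.split(",")]
            kept = [beta for beta in betas if beta and beta != INTERLEAVED]
            if not kept:
                continue  # omit the header when no betas remain
            value = ",".join(kept)
        updated[name] = value
    return updated


# "example-beta" is a placeholder for any other beta you use.
headers = {"anthropic-beta": f"{INTERLEAVED},example-beta"}
print(drop_interleaved_beta(headers))  # {'anthropic-beta': 'example-beta'}
```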

## Handle responses with no thinking

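With adaptive thinking, Claude thinks only when the request calls for it, so some responses have no thinking block. Update code that expects one in every response.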

| Behavior | Extended thinking | Adaptive thinking |
| ----- | ----- | ----- |
| When Claude thinks | At the start of each assistant turn | When the request calls for it |
| Depth | `budget_tokens` | `output_config.effort` |
| Thinking between tool calls | With a beta, on the models in [Interleaving by model](https://platform.claude.com/docs/en/build-with-claude/extended-thinking/reference#interleaving-by-model) | Always possible |
| Final assistant turn | Must start with a thinking block | Can start with any block |
| Forced tool use | Returns an error | Depends on the model |
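
Code that reads `content[0]` as thinking and `content[1]` as the answer breaks when the thinking block is absent. A minimal sketch of reading by block type instead: `split_content` is a hypothetical helper, and it assumes JSON content blocks where a `thinking` block carries its text in a `thinking` field.

```python
def split_content(content: list[dict]) -> tuple[list[str], str]:
    """Hypothetical helper: return (thinking texts, joined answer text)."""
    thinking, answer = [], []
    for block in content:
        if block["type"] == "thinking":
            # Assumption: the text is in the "thinking" field. It can be empty.
            thinking.append(block.get("thinking", ""))
        elif block["type"] == "text":
            answer.append(block["text"])
        # Other block types, such as tool calls, are skipped here.
    return thinking, "".join(answer)


# Illustrative content arrays, not real model output.
with_thinking = [
    {"type": "thinking", "thinking": "Compare both orders."},
    {"type": "text", "text": "Apply the discount first."},
]
without_thinking = [{"type": "text", "text": "Apply the discount first."}]

print(split_content(with_thinking)[1] == split_content(without_thinking)[1])  # True
```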

If you also change models, check two defaults:

* Claude 4.7 and later models return empty thinking text unless you set `display` to `"summarized"`.
* Claude 4.6 and later models keep earlier thinking blocks in the context and bill them as input, whereas Claude Haiku 4.5 strips them.
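
To opt in to visible thinking only where your product shows it, you can build the setting in one place. This sketch assumes `display` goes inside the `thinking` object, and `adaptive_thinking` is a hypothetical helper.

```python
def adaptive_thinking(show_thinking: bool) -> dict:
    """Hypothetical helper: build the value for the thinking parameter."""
    config = {"type": "adaptive"}
    if show_thinking:
        # Assumption: display is a field of the thinking object.
        config["display"] = "summarized"
    return config


print(adaptive_thinking(show_thinking=True))
# {'type': 'adaptive', 'display': 'summarized'}
```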

## Test before you move traffic

Run a sample of real requests with the new settings. Compare answer quality, latency, and `usage.output_tokens_details.thinking_tokens` with your earlier results. If responses end with a `stop_reason` of `max_tokens`, raise `max_tokens` or lower the effort level.
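
A small summary makes the two samples easy to compare. This sketch assumes you log each response as JSON along with a latency you measured yourself. `summarize`, `latency_s`, and `response` are hypothetical names, the numbers are made up, and answer quality is left to your own evaluations.

```python
from statistics import mean, median


def summarize(runs: list[dict]) -> dict:
    """Hypothetical helper: summarize runs shaped as {latency_s, response}."""
    thinking_tokens = []
    truncated = 0
    for run in runs:
        response = run["response"]
        details = response["usage"].get("output_tokens_details")
        # output_tokens_details can be null, so skip runs that have no count.
        if details is not None:
            thinking_tokens.append(details["thinking_tokens"])
        if response["stop_reason"] == "max_tokens":
            truncated += 1
    return {
        "median_latency_s": median(run["latency_s"] for run in runs),
        "mean_thinking_tokens": mean(thinking_tokens) if thinking_tokens else None,
        "truncated_share": truncated / len(runs),
    }


# Illustrative values only.
runs = [
    {
        "latency_s": 2.0,
        "response": {"stop_reason": "end_turn", "usage": {}},
    },
    {
        "latency_s": 6.0,
        "response": {
            "stop_reason": "max_tokens",
            "usage": {"output_tokens_details": {"thinking_tokens": 3000}},
        },
    },
]
summary = summarize(runs)
print(summary["truncated_share"])  # 0.5
```

Call it once on the earlier results and once on the new sample, then compare the two summaries.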

## Checklist

* [ ] Remove `budget_tokens` and set `thinking.type` to `"adaptive"`.
* [ ] Set `output_config.effort` from your own evaluations.
* [ ] Remove the `interleaved-thinking-2025-05-14` beta.
* [ ] Read responses by block type, with or without thinking.
* [ ] Set `display` to `"summarized"` if you show thinking text.
* [ ] Check that `max_tokens` leaves room for thinking and the answer.
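
The request-side items in this checklist can be checked in a unit test. This is a minimal sketch: `remaining_steps` is a hypothetical helper, and it assumes `display` goes inside the `thinking` object. Response handling and `max_tokens` headroom still need real test traffic.

```python
def remaining_steps(request: dict, betas: list[str], shows_thinking: bool) -> list[str]:
    """Hypothetical helper: list request-side checklist items left to do."""
    thinking = request.get("thinking") or {}
    steps = []
    if "budget_tokens" in thinking:
        steps.append("remove budget_tokens")
    if thinking.get("type") != "adaptive":
        steps.append("set thinking.type to adaptive")
    if "effort" not in (request.get("output_config") or {}):
        steps.append("set output_config.effort")
    if "interleaved-thinking-2025-05-14" in betas:
        steps.append("remove the interleaved thinking beta")
    # Assumption: display is a field of the thinking object.
    if shows_thinking and thinking.get("display") != "summarized":
        steps.append("set display")
    return steps


migrated = {"thinking": {"type": "adaptive"}, "output_config": {"effort": "high"}}
print(remaining_steps(migrated, betas=[], shows_thinking=False))  # []
```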

## Earlier versions

To roll back on Claude Opus 4.6 or Claude Sonnet 4.6, set `thinking.type` back to `"enabled"` and restore `budget_tokens` between turns. The next request misses the cache. You can’t roll back on Claude 4.7 and later models, because they reject `"enabled"`. For retirement dates, see [Model deprecations](https://platform.claude.com/docs/en/about-claude/model-deprecations).
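
A rollback path can refuse unsupported models before the request is sent. In this sketch, `roll_back` is a hypothetical helper. It assumes your requests use the exact model IDs shown and that the earlier request set no effort level, as in the budget example on this page.

```python
import copy

# The two models this page describes a rollback for.
ROLLBACK_MODELS = {"claude-opus-4-6", "claude-sonnet-4-6"}


def roll_back(request: dict, budget_tokens: int) -> dict:
    """Hypothetical helper: return a copy that uses a thinking budget again."""
    if request["model"] not in ROLLBACK_MODELS:
        raise ValueError(f"no rollback for {request['model']}")

    updated = copy.deepcopy(request)
    thinking = updated.setdefault("thinking", {})
    thinking["type"] = "enabled"
    thinking["budget_tokens"] = budget_tokens

    # Assumption: the earlier request set no effort level, so remove it.
    output_config = updated.get("output_config") or {}
    output_config.pop("effort", None)
    if not output_config:
        updated.pop("output_config", None)
    return updated


adaptive = {
    "model": "claude-sonnet-4-6",
    "thinking": {"type": "adaptive"},
    "output_config": {"effort": "high"},
}
restored = roll_back(adaptive, 10000)
print(restored["thinking"])  # {'type': 'enabled', 'budget_tokens': 10000}
```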

## More on extended thinking

<CardGroup cols={2}>
  <Card title="Extended thinking" icon="clock" href="https://platform.claude.com/docs/en/build-with-claude/extended-thinking">
    A deprecated setting for earlier models. Set a fixed thinking budget with `budget_tokens` where adaptive thinking isn’t available.
  </Card>

  <Card title="Troubleshooting" icon="tool" href="https://platform.claude.com/docs/en/build-with-claude/extended-thinking/troubleshooting">
    Fix errors about `budget_tokens` and `"enabled"`, and thinking that’s missing between tool calls.
  </Card>
</CardGroup>

## Reference

<CardGroup cols={2}>
  <Card title="Extended thinking reference" icon="file" href="https://platform.claude.com/docs/en/build-with-claude/extended-thinking/reference">
    Budget rules, model support, interleaving, turn structure, and caching for extended thinking.
  </Card>
</CardGroup>