---
title: Extended thinking troubleshooting
url: https://platform.claude.com/docs/en/build-with-claude/extended-thinking/troubleshooting
description: Fix errors about budget_tokens and "enabled", and thinking that's missing between tool calls.
featureMetadata:
  supportedModels:
    - claude-mythos-preview
    - claude-haiku-4-5-20251001
    - claude-opus-4-6
    - claude-sonnet-4-6
    - claude-opus-4-5-20251101
  supportedPlatforms:
    Claude API: stable
    Amazon Bedrock: stable
    Amazon Bedrock (bedrock-runtime): stable
    Claude Platform on AWS: stable
    Claude Models on Google Cloud (Anthropic managed): stable
    Claude Models on Google Cloud (Google managed): stable
    Microsoft Foundry: stable
---

## Claude doesn’t think after tool results

Send the `interleaved-thinking-2025-05-14` beta. [Interleaving by model](https://platform.claude.com/docs/en/build-with-claude/extended-thinking/reference#interleaving-by-model), in Extended thinking reference, lists the models where it works. Without the beta, Claude thinks once, at the start of the turn. Claude Opus 4.6 ignores the beta, so use [adaptive thinking](https://platform.claude.com/docs/en/build-with-claude/thinking/adaptive) there.
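
A minimal sketch of where the beta goes, assuming a raw HTTP request to the Claude API, where betas are sent in the `anthropic-beta` header. The `interleaved_request` helper is hypothetical, and the model and token counts are placeholders. Confirm that your model supports interleaving first. Other platforms may pass betas differently.

```python
def interleaved_request(api_key, messages, tools):
    """Hypothetical helper: build headers and body without sending them."""
    headers = {
        "x-api-key": api_key,
        "anthropic-version": "2026-10-21",
        "content-type": "application/json",
        # The beta that lets Claude think again after tool results.
        "anthropic-beta": "interleaved-thinking-2025-05-14",
    }
    body = {
        # Assumption: placeholder model and token counts.
        "model": "claude-opus-4-5-20251101",
        "max_tokens": 16000,
        "thinking": {"type": "enabled", "budget_tokens": 8000},
        "tools": tools,
        "messages": messages,
    }
    return headers, body


headers, body = interleaved_request(
    "placeholder-key",
    messages=[{"role": "user", "content": "What is the weather in Paris?"}],
    tools=[],  # Placeholder: pass your tool definitions here.
)
```

Building every request in the tool loop through one helper keeps the header from being dropped partway through the turn.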

## A response has no thinking block, and there was no error

Send the assistant turn back whole, starting with its thinking block. When the turn in progress doesn’t start with one, the API serves the request with thinking off. This happens when code drops the block during a tool loop or when the request ends with a prefill.
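
One way to keep the block during a tool loop is to append the response content as is instead of rebuilding it from the tool calls. This sketch assumes the content blocks are plain dictionaries. The `continue_tool_loop` helper, the `get_weather` tool, and all sample values are hypothetical.

```python
def continue_tool_loop(messages, response_content, results):
    """Hypothetical helper: `results` maps each tool_use id to its output."""
    tool_results = [
        {
            "type": "tool_result",
            "tool_use_id": block["id"],
            "content": results[block["id"]],
        }
        for block in response_content
        if block["type"] == "tool_use"
    ]
    return messages + [
        # Send every block back in its original order, including thinking.
        {"role": "assistant", "content": response_content},
        {"role": "user", "content": tool_results},
    ]


# Hypothetical response content with placeholder values.
response_content = [
    {"type": "thinking", "thinking": "Check the weather.", "signature": "placeholder"},
    {"type": "tool_use", "id": "tool_1", "name": "get_weather", "input": {"city": "Paris"}},
]
messages = continue_tool_loop(
    [{"role": "user", "content": "What is the weather in Paris?"}],
    response_content,
    {"tool_1": "Sunny"},
)
```

The filter on `tool_use` only builds the results. Applying the same filter to the assistant message would drop the thinking block.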

## Changing effort doesn’t change the thinking

Change `budget_tokens`. With extended thinking, the budget sets the depth of thinking. On Claude Opus 4.5, effort shapes the whole response and works together with the budget.
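
If your code exposes a depth setting, it can map that setting to a budget. A minimal sketch, where the `with_depth` helper, the level names, and the token counts are all hypothetical and not recommended values:

```python
# Assumption: illustrative level names and budgets, to be tuned per task.
BUDGETS = {"shallow": 2000, "deep": 12000}


def with_depth(body, depth):
    """Hypothetical helper: return a copy of the body with the budget for `depth`."""
    thinking = {"type": "enabled", "budget_tokens": BUDGETS[depth]}
    # Other fields, including any effort setting, are copied unchanged.
    return {**body, "thinking": thinking}


base = {"model": "claude-opus-4-5-20251101", "max_tokens": 16000, "messages": []}
deep = with_depth(base, "deep")
```

Pick the depth before a conversation starts, because the budget is part of the cached prompt.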

## Cache hits drop to zero

Keep `budget_tokens` the same for the whole conversation. The value is part of the cached prompt, so changing it causes a cache miss on messages that were already cached.
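
One way to enforce this is to fix the budget in an immutable object when the conversation starts and build every request from it. In this sketch, `ConversationConfig` and the values are hypothetical, and the messages are assumed to carry their own cache breakpoints.

```python
from dataclasses import dataclass


@dataclass(frozen=True)  # Assigning to a field after creation raises an error.
class ConversationConfig:
    """Hypothetical per-conversation settings."""

    model: str
    max_tokens: int
    budget_tokens: int

    def request_body(self, messages):
        # Assumption: `messages` already includes any cache breakpoints.
        return {
            "model": self.model,
            "max_tokens": self.max_tokens,
            "thinking": {"type": "enabled", "budget_tokens": self.budget_tokens},
            "messages": messages,
        }


# Placeholder values.
config = ConversationConfig("claude-opus-4-5-20251101", 16000, 8000)
first = config.request_body([{"role": "user", "content": "Hello"}])
second = config.request_body(
    [
        {"role": "user", "content": "Hello"},
        {"role": "assistant", "content": "Hi"},
        {"role": "user", "content": "Continue"},
    ]
)
```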

## Errors

The API returns each of these errors as an HTTP 400 `invalid_request_error` response.

### Extended thinking not supported

```text wrap
"thinking.type.enabled" is not supported for this model. Use "thinking.type.adaptive" and "output_config.effort" to control thinking behavior.
```

The model doesn’t support extended thinking. To move the request to adaptive thinking and effort, follow [Extended thinking migration](https://platform.claude.com/docs/en/build-with-claude/extended-thinking/migration).
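
A minimal sketch of the change the error message asks for, using the two fields it names. The `to_adaptive` helper and the model name are hypothetical, and `"medium"` is an assumed effort level. A full migration may involve more changes.

```python
def to_adaptive(body, effort):
    """Hypothetical helper: swap a fixed budget for adaptive thinking and effort."""
    updated = dict(body)
    # Replacing the whole object also removes budget_tokens.
    updated["thinking"] = {"type": "adaptive"}
    # Keep any other output_config fields already on the request.
    updated["output_config"] = {**body.get("output_config", {}), "effort": effort}
    return updated


old = {
    "model": "placeholder-model",  # Hypothetical model name.
    "max_tokens": 16000,
    "thinking": {"type": "enabled", "budget_tokens": 8000},
    "messages": [],
}
new = to_adaptive(old, "medium")  # Assumption: the model accepts this level.
```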

### Budget not less than `max_tokens`

```text wrap
`max_tokens` must be greater than `thinking.budget_tokens`. Please consult our documentation at https://platform.claude.com/docs/en/build-with-claude/extended-thinking#max-tokens-and-context-window-size-with-extended-thinking
```

The budget is equal to or larger than `max_tokens`, and interleaving isn’t in effect. Thinking tokens count toward `max_tokens`, so the budget must leave room for the answer. Raise `max_tokens` or lower the budget.
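
Deriving `max_tokens` from the budget keeps the two values in order. A minimal sketch, where the `size_request` helper, its `answer_tokens` parameter, and the numbers are hypothetical:

```python
def size_request(budget_tokens, answer_tokens):
    """Hypothetical helper: reserve `answer_tokens` on top of the budget."""
    if answer_tokens < 1:
        raise ValueError("answer_tokens must be at least 1")
    return {
        # Always greater than the budget, because answer_tokens is positive.
        "max_tokens": budget_tokens + answer_tokens,
        "thinking": {"type": "enabled", "budget_tokens": budget_tokens},
    }


sizes = size_request(8000, 4000)  # Placeholder values; max_tokens is 12000.
```

The sum still has to fit within the model’s output limit, which this sketch doesn’t check.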

### Budget under the minimum

```text wrap
thinking.enabled.budget_tokens: Input should be greater than or equal to 1024
```

The budget is under the minimum. Set `budget_tokens` to 1,024 or more.
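
Code that computes the budget as a share of `max_tokens` can fall under the minimum on small requests. This sketch applies the floor and assumes interleaving isn’t in effect, so the budget must also stay under `max_tokens`. The `budget_from_share` helper and the 50% share are hypothetical.

```python
MIN_BUDGET = 1024  # The minimum from the error message.


def budget_from_share(max_tokens, share=0.5):
    """Hypothetical helper: spend a share of max_tokens on thinking."""
    budget = max(MIN_BUDGET, int(max_tokens * share))
    # Assumption: no interleaving, so the budget must be less than max_tokens.
    if budget >= max_tokens:
        raise ValueError("max_tokens must be greater than the budget")
    return budget


small = budget_from_share(1500)  # 750 is raised to 1024.
large = budget_from_share(16000)  # 8000 is already above the minimum.
```

Without interleaving, no budget is valid when `max_tokens` is 1,024 or less, so the helper raises an error in that case.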

### Budget larger than the context window

```text wrap
`thinking.budget_tokens` should not exceed maximum possible tokens in the context window.
```

With the interleaved thinking beta, the budget is larger than the model’s context window. Lower the budget to the context window size or less.
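
A minimal sketch that caps the budget before the request is sent. The `cap_budget` helper is hypothetical, and the window size is a placeholder, so use the value for your model.

```python
def cap_budget(budget_tokens, context_window):
    """Hypothetical helper: limit the budget to the context window size."""
    return min(budget_tokens, context_window)


context_window = 200_000  # Assumption: placeholder size, varies by model.
thinking = {
    "type": "enabled",
    "budget_tokens": cap_budget(250_000, context_window),  # Capped at 200000.
}
```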

### Forced tool use

```text wrap
Thinking may not be enabled when tool_choice forces tool use.
```

The `tool_choice` type is `any` or `tool` (a named tool), and both force tool use. Set the type to `auto` or `none`.
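
One option is to relax a forced choice whenever extended thinking is on. A minimal sketch, where the `relax_tool_choice` helper and the `get_weather` tool are hypothetical:

```python
def relax_tool_choice(body):
    """Hypothetical helper: switch a forced tool_choice to auto when thinking is enabled."""
    thinking_on = body.get("thinking", {}).get("type") == "enabled"
    choice = body.get("tool_choice", {})
    if not (thinking_on and choice.get("type") in ("any", "tool")):
        return body
    # Drop the tool name, which only applies to a named tool, and keep other keys.
    relaxed = {key: value for key, value in choice.items() if key != "name"}
    relaxed["type"] = "auto"
    return {**body, "tool_choice": relaxed}


body = relax_tool_choice(
    {
        "thinking": {"type": "enabled", "budget_tokens": 8000},
        "tool_choice": {"type": "tool", "name": "get_weather"},  # Hypothetical tool.
    }
)
```

With `auto`, Claude decides whether to call a tool. If you need a specific tool, ask for it in the prompt and handle responses that don’t call it.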

## More on extended thinking

<CardGroup cols={2}>
  <Card title="Extended thinking" icon="clock" href="https://platform.claude.com/docs/en/build-with-claude/extended-thinking">
    A deprecated setting for earlier models. Set a fixed thinking budget with `budget_tokens` where adaptive thinking isn’t available.
  </Card>

  <Card title="Migration" icon="arrow-right" href="https://platform.claude.com/docs/en/build-with-claude/extended-thinking/migration">
    Move requests that set `budget_tokens` to adaptive thinking and effort.
  </Card>
</CardGroup>

## Reference

<CardGroup cols={2}>
  <Card title="Extended thinking reference" icon="file" href="https://platform.claude.com/docs/en/build-with-claude/extended-thinking/reference">
    Budget rules, model support, interleaving, turn structure, and caching for extended thinking.
  </Card>
</CardGroup>
