---
title: Extended thinking reference
url: https://platform.claude.com/docs/en/build-with-claude/extended-thinking/reference
description: Budget rules, model support, interleaving, turn structure, and caching for extended thinking.
featureMetadata:
  supportedModels:
    - claude-mythos-preview
    - claude-haiku-4-5-20251001
    - claude-opus-4-6
    - claude-sonnet-4-6
    - claude-opus-4-5-20251101
  supportedPlatforms:
    Claude API: stable
    Amazon Bedrock: stable
    Amazon Bedrock (bedrock-runtime): stable
    Claude Platform on AWS: stable
    Claude Models on Google Cloud (Anthropic managed): stable
    Claude Models on Google Cloud (Google managed): stable
    Microsoft Foundry: stable
---

Extended thinking is deprecated. Its blocks, display, streaming, and billing follow the same rules as adaptive thinking, which are described in [Thinking blocks](https://platform.claude.com/docs/en/build-with-claude/thinking/reference/blocks).

## Request fields

For the request fields, see `thinking_config_enabled` under `messages` in [the API reference](https://platform.claude.com/docs/en/api/messages#thinking_config_enabled).
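
As a minimal sketch, a request body with extended thinking turned on might look like this. The token counts and the prompt are illustrative assumptions, and the API reference is the authority on the field shapes.

```python
import json

# Illustrative values: the token counts and prompt are assumptions.
request = {
    "model": "claude-opus-4-5-20251101",
    "max_tokens": 16000,  # hard limit on output, thinking included
    "thinking": {
        "type": "enabled",
        "budget_tokens": 10000,  # at least 1,024 and less than max_tokens
    },
    "messages": [{"role": "user", "content": "Plan a three-step data migration."}],
}

print(json.dumps(request, indent=2))
```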

## Budget limits

| Limit | Value | At the limit |
| ----- | ----- | ----- |
| Minimum `budget_tokens` | 1,024 tokens | A smaller value returns a 400 error. |
| Maximum `budget_tokens` | Less than `max_tokens` | An equal or larger value returns a 400 error. |
| Maximum `budget_tokens` with interleaving | The model’s context window | A larger value returns a 400 error. |
| Thinking tokens used | The budget that you set | Not enforced. Thinking can use fewer or more tokens than the budget, and `max_tokens` is the hard limit. |

With interleaving, the budget covers all the thinking blocks of one assistant turn, so it can be larger than `max_tokens`.
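
These limits can be sketched as a client-side check that runs before you send a request. The helper `check_budget`, its messages, and the 200,000-token context window are assumptions for illustration. The messages aren’t the API’s error text.

```python
from typing import Optional

MIN_BUDGET = 1024


def check_budget(
    budget_tokens: int,
    max_tokens: int,
    context_window: int,
    interleaved: bool = False,
) -> Optional[str]:
    """Hypothetical helper: return a problem description, or None if the budget fits."""
    if budget_tokens < MIN_BUDGET:
        return "budget_tokens is below the minimum"
    if interleaved:
        # The budget spans the whole turn, so the context window is the cap.
        if budget_tokens > context_window:
            return "budget_tokens exceeds the context window"
    elif budget_tokens >= max_tokens:
        return "budget_tokens must be less than max_tokens"
    return None


CONTEXT_WINDOW = 200_000  # assumed value; look up the window for your model

print(check_budget(20_000, 16_000, CONTEXT_WINDOW))
# budget_tokens must be less than max_tokens
print(check_budget(20_000, 16_000, CONTEXT_WINDOW, interleaved=True))
# None
```

Passing this check doesn’t bound how much thinking occurs, because only `max_tokens` is enforced.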

## Models

| Model | Extended thinking | Adaptive thinking | Effort |
| ----- | ----- | ----- | ----- |
| Claude Mythos Preview | Yes | Yes | Yes |
| Claude Opus 4.6 | Yes, deprecated | Yes | Yes |
| Claude Sonnet 4.6 | Yes, deprecated | Yes | Yes |
| Claude Opus 4.5 | Yes | No | Yes, together with the budget |
| Claude Haiku 4.5 | Yes | No | No |

All other models listed under [Thinking types by model](https://platform.claude.com/docs/en/build-with-claude/thinking/reference/configuration#thinking-types-by-model) in Thinking configuration return a 400 error for `"enabled"`. Claude Sonnet 4.5, Claude Opus 4.1, Claude Opus 4, and Claude Sonnet 4 support only extended thinking, on the platforms that still serve them. See [Model deprecations](https://platform.claude.com/docs/en/about-claude/model-deprecations) for their status.
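
One way to apply the table is to prefer adaptive thinking wherever it’s available and fall back to a budget elsewhere. In this sketch, the helper `thinking_fields` is hypothetical, and the `{"type": "adaptive"}` and `output_config.effort` shapes are assumptions to confirm in the API reference.

```python
# Model ID -> (supports adaptive thinking, supports effort), per the table.
SUPPORT = {
    "claude-mythos-preview": (True, True),
    "claude-opus-4-6": (True, True),
    "claude-sonnet-4-6": (True, True),
    "claude-opus-4-5-20251101": (False, True),
    "claude-haiku-4-5-20251001": (False, False),
}


def thinking_fields(model: str, budget_tokens: int, effort: str) -> dict:
    """Hypothetical helper: build the thinking-related request fields."""
    adaptive, supports_effort = SUPPORT[model]
    if adaptive:
        # Assumed shape for adaptive thinking; the budget isn't sent.
        fields = {"thinking": {"type": "adaptive"}}
    else:
        fields = {"thinking": {"type": "enabled", "budget_tokens": budget_tokens}}
    if supports_effort:
        # Assumed location of the effort setting.
        fields["output_config"] = {"effort": effort}
    return fields


for model_id in SUPPORT:
    print(model_id, thinking_fields(model_id, 8000, "medium"))
```

Claude Opus 4.5 is the only model in the table that gets both a budget and an effort level from this helper.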

## Interleaving by model

With extended thinking, Claude thinks between tool calls only when the request includes the `interleaved-thinking-2025-05-14` beta.

| Model | With the beta |
| ----- | ----- |
| Claude Opus 4.5, Claude Haiku 4.5 | Interleaves |
| Claude Sonnet 4.5, Claude Opus 4.1, Claude Opus 4, Claude Sonnet 4 | Interleaves |
| Claude Sonnet 4.6 | Interleaves. This use is deprecated, so use adaptive thinking. |
| Claude Opus 4.6 | No effect. Only adaptive thinking interleaves. |
| Models that reject `"enabled"` | No effect. Adaptive thinking interleaves with no beta. |

The Claude API, Amazon Bedrock (`bedrock-mantle`), Claude Platform on AWS, Claude Models on Google Cloud (Anthropic managed), and Claude Models on Google Cloud (Google managed) accept the beta on any model and ignore it where it has no effect. On Amazon Bedrock (`bedrock-runtime`), send the beta in the `anthropic_beta` array of the request body.
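
This sketch shows where the beta might go on each platform. The helper `add_interleaving` and the platform labels are hypothetical. It assumes that platforms other than `bedrock-runtime` read the beta from a comma-separated `anthropic-beta` header, as the Claude API does, so check that for your platform.

```python
BETA = "interleaved-thinking-2025-05-14"


def add_interleaving(platform: str, headers: dict, body: dict) -> tuple:
    """Hypothetical helper: return copies of headers and body with the beta added."""
    headers, body = dict(headers), dict(body)
    if platform == "bedrock-runtime":
        # This platform takes betas in the request body.
        body["anthropic_beta"] = [*body.get("anthropic_beta", []), BETA]
    else:
        # Assumption: other platforms take a comma-separated header.
        existing = headers.get("anthropic-beta")
        headers["anthropic-beta"] = f"{existing},{BETA}" if existing else BETA
    return headers, body


# With interleaving, the budget can be larger than max_tokens.
base = {"max_tokens": 4000, "thinking": {"type": "enabled", "budget_tokens": 10000}}

api_headers, api_body = add_interleaving("claude-api", {}, base)
bedrock_headers, bedrock_body = add_interleaving("bedrock-runtime", {}, base)

print(api_headers)  # {'anthropic-beta': 'interleaved-thinking-2025-05-14'}
print(bedrock_body["anthropic_beta"])  # ['interleaved-thinking-2025-05-14']
```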

## Turn structure

* Claude thinks at the start of each assistant turn that you don’t prefill.
* The final assistant turn of the request has to start with a thinking block. If it doesn’t, the API serves the request with thinking off.
* The rules in [Thinking with tool use](https://platform.claude.com/docs/en/build-with-claude/thinking/reference/tool-use) apply too.
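
Because a missing thinking block turns thinking off without an error, a local check can help. This sketch assumes that one assistant turn spans a whole tool-use loop and that a `redacted_thinking` block also counts as a thinking block. The helpers, the `get_weather` tool, the IDs, and the signature are hypothetical.

```python
def is_tool_result(message: dict) -> bool:
    """Hypothetical helper: True if the message holds only tool results."""
    content = message["content"]
    return isinstance(content, list) and all(b["type"] == "tool_result" for b in content)


def keeps_thinking_on(messages: list) -> bool:
    """Hypothetical helper: check the first block of the final assistant turn."""
    start = None
    # Assumption: tool results continue the turn, and any other user message ends it.
    for i in range(len(messages) - 1, -1, -1):
        if messages[i]["role"] == "assistant":
            start = i
        elif not is_tool_result(messages[i]):
            break
    if start is None:
        return True  # no assistant turn in progress
    content = messages[start]["content"]
    if not isinstance(content, list) or not content:
        return False  # for example, a plain-text prefill
    return content[0]["type"] in ("thinking", "redacted_thinking")


# Hypothetical blocks from an earlier response.
thinking = {"type": "thinking", "thinking": "Check the weather.", "signature": "placeholder"}
tool_use = {"type": "tool_use", "id": "tool_1", "name": "get_weather", "input": {"city": "Paris"}}
question = {"role": "user", "content": "What's the weather in Paris?"}
result = {
    "role": "user",
    "content": [{"type": "tool_result", "tool_use_id": "tool_1", "content": "18 C"}],
}

kept = [question, {"role": "assistant", "content": [thinking, tool_use]}, result]
stripped = [question, {"role": "assistant", "content": [tool_use]}, result]

print(keeps_thinking_on(kept))  # True
print(keeps_thinking_on(stripped))  # False
```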

## Other request fields

| Field | With extended thinking |
| ----- | ----- |
| `tool_choice` | Only `auto` and `none` |
| `max_tokens: 0` | 400 error, so [cache pre-warming](https://platform.claude.com/docs/en/build-with-claude/prompt-caching#pre-warming-the-cache) isn’t possible |
| `temperature`, `top_p`, `top_k` | Limited while thinking is on. See [Sampling parameters](https://platform.claude.com/docs/en/build-with-claude/thinking/reference/configuration#sampling-parameters) in Thinking configuration. |
| A prefilled response | Served with thinking off, on models that accept prefill |
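
The restrictions in this table can be sketched as a pre-flight review of a request body. The helper `review_request` and its notes are hypothetical. It assumes that `tool_choice` is an object with a `type` field, and it only flags sampling parameters because their exact limits are on the configuration page.

```python
def review_request(request: dict) -> list:
    """Hypothetical helper: list fields that conflict with extended thinking."""
    notes = []
    # Assumption: an omitted tool_choice behaves like auto.
    choice = request.get("tool_choice", {"type": "auto"})["type"]
    if choice not in ("auto", "none"):
        notes.append(f"tool_choice {choice} isn't supported")
    if request.get("max_tokens") == 0:
        notes.append("max_tokens 0 returns a 400 error")
    for field in ("temperature", "top_p", "top_k"):
        if field in request:
            notes.append(f"check the limits on {field}")
    messages = request.get("messages", [])
    # A trailing assistant message is treated as a prefill here.
    if messages and messages[-1]["role"] == "assistant":
        notes.append("a prefill turns thinking off, on models that accept prefill")
    return notes


example = {
    "max_tokens": 16000,
    "tool_choice": {"type": "any"},
    "top_k": 40,
    "messages": [{"role": "user", "content": "Hello"}],
}

print(review_request(example))
```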

## Prompt caching

Changing `budget_tokens` causes a cache miss for cached messages, and it can cause one for cached tools and system prompts too. These token counts come from a conversation on Claude Sonnet 4.6 with a cache breakpoint in the first message:

| Request | `budget_tokens` | Tokens written to the cache | Tokens read from the cache |
| ----- | ----- | ----- | ----- |
| 1 | 4,000 | 1,370 | 0 |
| 2 | 4,000 | 0 | 1,370 |
| 3 | 8,000 | 1,370 | 0 |
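
A toy model reproduces this pattern if you assume that the budget is part of the cache key for messages. The `simulate` helper is hypothetical, isn’t how the cache is implemented, and ignores cache expiry.

```python
PREFIX_TOKENS = 1370  # cached prefix size from the table


def simulate(budgets: list) -> list:
    """Hypothetical model: return (budget, written, read) for each request."""
    cached = set()  # assumption: one cache entry per budget value
    rows = []
    for budget in budgets:
        if budget in cached:
            rows.append((budget, 0, PREFIX_TOKENS))  # hit: read the prefix
        else:
            cached.add(budget)
            rows.append((budget, PREFIX_TOKENS, 0))  # miss: write the prefix
    return rows


print(simulate([4000, 4000, 8000]))
# [(4000, 1370, 0), (4000, 0, 1370), (8000, 1370, 0)]
```

To keep reading from the cache, keep `budget_tokens` the same across a conversation.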

## More on extended thinking

<CardGroup cols={2}>
  <Card title="Extended thinking" icon="clock" href="https://platform.claude.com/docs/en/build-with-claude/extended-thinking">
    A deprecated setting for earlier models. Set a fixed thinking budget with `budget_tokens` where adaptive thinking isn’t available.
  </Card>

  <Card title="Migration" icon="arrow-right" href="https://platform.claude.com/docs/en/build-with-claude/extended-thinking/migration">
    Move requests that set `budget_tokens` to adaptive thinking and effort.
  </Card>

  <Card title="Troubleshooting" icon="tool" href="https://platform.claude.com/docs/en/build-with-claude/extended-thinking/troubleshooting">
    Fix errors about `budget_tokens` and `"enabled"`, and thinking that’s missing between tool calls.
  </Card>
</CardGroup>